---
description: Figure out why the Agent Battle stack isn't working and fix it
---

Something broke mid-session. Diagnose and fix the infrastructure
without touching the participant's `AGENT` config.

## Health check (run all of these, then reason from the results)

```bash
echo "── processes ──"
ps -eo pid,comm,args | grep -E 'java.*server.jar|node.*bot.js|node.*server.mjs|cloudflared' | grep -v grep
echo "── bot state (local) ──"
curl -fsS -m 3 http://localhost:8088/state 2>&1 | head -c 400 || echo "(unreachable)"
echo "── relay registration ──"
. .env.setup 2>/dev/null
[ -n "${RELAY_URL:-}" ] && curl -fsS -m 5 "${RELAY_URL%/}/p/${RELAY_KEY}/status" 2>&1 || echo "(no .env.setup — run ./setup.sh first)"
echo "── event server ──"
curl -fsS -m 5 "${LEADERBOARD_URL:-http://localhost:8888/api}/leaderboard" 2>&1 | head -c 200 || echo "(unreachable)"
echo "── recent errors ──"
tail -20 /tmp/mc-server.log /tmp/mc-bot.log /tmp/event-local.log 2>/dev/null
grep '\[relay\]' /tmp/mc-bot.log 2>/dev/null | tail -10
```
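
If the raw output is hard to scan, it can be reduced to one word per
check. This is a minimal sketch: `proc_state` and `relay_state` are
hypothetical helpers, and `relay_state` looks only for
`"connected":false`.

```bash
# Hypothetical helper: reads `ps` output on stdin and prints up or down
# depending on whether any non-grep line matches the regex in $1.
proc_state() {
  if grep -v grep | grep -Eq "$1"; then echo up; else echo down; fi
}

# Hypothetical helper: reads the relay status body on stdin.
relay_state() {
  local body
  body=$(tr -d '[:space:]')   # tolerate pretty-printed JSON
  case "$body" in
    *'"connected":false'*) echo down ;;
    *)                     echo unknown ;;
  esac
}
```

For example, `ps -eo pid,comm,args | proc_state 'node.*bot\.js'`.
`unknown` stays separate from `down` so an empty or failed response is
not mistaken for a dropped WebSocket.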

## Decision tree

- **No `java` process** → server died. `./setup.sh --restart`.
- **No `node bot.js` process** → bot died (often heap OOM after long
  runs, or kicked by server). `./setup.sh --restart`.
- **Bot state unreachable but process alive** → bot hung. Kill and
  restart: `./setup.sh --restart`.
- **Bot reachable locally, relay status `"connected":false`** → the
  bot's outbound WebSocket to the event server is down. Look at the
  `[relay]` lines in `/tmp/mc-bot.log`:
  - `reconnecting in Ns` lines → the bot is retrying. If the event
    server is up (`curl "$EVENT_URL/api/config"` succeeds), wait ~30s.
    If the relay still shows disconnected, `./setup.sh --restart`.
  - `superseded by another registration` → they ran setup on two
    machines with the same copied repo/key.
    `rm .relay-key && ./setup.sh --restart` mints a fresh key on this
    machine.
- **Event server unreachable** (`$EVENT_URL/api/config` fails) → that's
  the **facilitator's** problem (they restart it from their hosting
  dashboard). Nothing to fix on this machine; tell the participant
  to flag the facilitator. Their bot reconnects automatically once
  the server is back.
- **`my_agent.py` says "no tools"** or hangs at "looking for existing
  agent" forever → stale `.agent_cache.json` pointing at a dead agent.
  `rm -f .agent_cache.json` and retry.
- **Viewer at :8088/view is blank blue** → prismarine-viewer y<0 bug.
  `(cd bot && node patch-viewer.cjs) && ./setup.sh --restart`, then
  hard-refresh the browser (Cmd-Shift-R / Ctrl-Shift-R).
- **SOLO mode: tunnel unreachable** →
  `rm -f /tmp/cf-tunnel-8888.log && ./setup.sh` re-mints the tunnel.
  The public hostname changes, so also `rm -f .agent_cache.json` (the
  agent's MCP URL moved).
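
The process, relay, and event-server branches can be sketched as one
function that prints a suggested action without running anything.
`triage` and its `up`/`down` arguments are hypothetical, and the sketch
assumes a facilitator-hosted event server (not SOLO mode).

```bash
# Hypothetical helper. Args 1-5 are up or down: java process, bot process,
# local /state, relay connection, event server. Arg 6 is the most recent
# [relay] log line. Assumption: the event server is facilitator-hosted.
triage() {
  local java="$1" bot="$2" state="$3" relay="$4" event="$5" last="$6"
  if [ "$java" = down ] || [ "$bot" = down ] || [ "$state" = down ]; then
    echo './setup.sh --restart'
  elif [ "$event" = down ]; then
    echo 'flag the facilitator'
  elif [ "$relay" = down ]; then
    case "$last" in
      *'superseded by another registration'*)
        echo 'rm .relay-key && ./setup.sh --restart' ;;
      *)
        echo 'wait ~30s, then ./setup.sh --restart if still disconnected' ;;
    esac
  else
    echo 'check the agent cache, viewer, and tunnel symptoms'
  fi
}
```

For example,
`triage up up up down up "$(grep '\[relay\]' /tmp/mc-bot.log | tail -n 1)"`.
The event server is tested before the relay because an outage there
also drops the bot's WebSocket, and a local restart would not help.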

## When in doubt

```bash
./setup.sh --restart && rm -f .agent_cache.json
```

This is the catch-all fix: fresh world, fresh bot, fresh relay
registration, fresh agent. It takes ~30s. Then tell them to re-run
`python3 my_agent.py`.
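
To confirm the bot is back before they re-run, one option is to poll
instead of guessing at the wait. A minimal sketch: `wait_until` is a
hypothetical helper, and a successful response from `/state` shows
the bot is reachable locally.

```bash
# Hypothetical helper: runs a command up to $1 times, sleeping $2 seconds
# after each failure. Returns 0 on the first success, 1 if all tries fail.
wait_until() {
  local tries="$1" delay="$2" i=0
  shift 2
  while [ "$i" -lt "$tries" ]; do
    if "$@" >/dev/null 2>&1; then return 0; fi
    i=$((i + 1))
    sleep "$delay"
  done
  return 1
}
```

For example,
`wait_until 15 3 curl -fsS -m 3 http://localhost:8088/state && echo reachable`.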

## Nuclear option (when even --restart doesn't fix it)

A fresh clone in a NEW directory has resolved at least one otherwise
undiagnosable relay-registration failure: the socket opens cleanly,
drops immediately with WebSocket close code 1006 (abnormal closure),
and the server never sees the message. Stop the old stack first:

```bash
./setup.sh --stop
cd ~ && git clone https://github.com/anthropics/cwc-workshops cwc-fresh
cd cwc-fresh/agent-battle
```

Then re-export their three env vars and run `./setup.sh` in the new
directory.
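
Before running setup, the exports can be checked without printing any
value. This is a minimal sketch: `check_env` is a hypothetical helper,
and the variable names are passed in rather than assumed.

```bash
# Hypothetical helper: reports whether each named variable is exported and
# non-empty. Prints names only, never values. Returns 1 if any is missing.
check_env() {
  local name missing=0
  for name in "$@"; do
    # printenv sees only exported variables, which is what setup.sh inherits.
    if [ -n "$(printenv "$name")" ]; then
      echo "$name: set"
    else
      echo "$name: missing"
      missing=1
    fi
  done
  return "$missing"
}
```

For example, `check_env ANTHROPIC_API_KEY`, extended with the names of
whichever other variables the participant exported.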

## Don't

- Don't touch `AGENT["system"]` or any participant-edited config;
  the problem is infrastructure, not their agent.
- Don't edit `bot/`, `harness/`, `event/`, `setup.sh`, or `host.sh`
  (workshop rules). If you find an actual bug in these, describe it;
  the facilitator can fix it upstream.
- Never echo their `ANTHROPIC_API_KEY` value into the chat.
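
Log tails and process listings can be filtered before they reach the
chat, in case the key ever appears in them. A minimal sketch:
`redact_key` is a hypothetical helper, and it assumes the key is
exported in the current shell.

```bash
# Hypothetical helper: copies stdin to stdout, replacing each literal
# occurrence of the key. Assumption: ANTHROPIC_API_KEY is exported.
redact_key() {
  awk '
    BEGIN { key = ENVIRON["ANTHROPIC_API_KEY"] }
    {
      rest = $0; out = ""
      # index() is a plain substring search, so no regex escaping is needed.
      while (key != "" && (i = index(rest, key)) > 0) {
        out = out substr(rest, 1, i - 1) "[redacted]"
        rest = substr(rest, i + length(key))
      }
      print out rest
    }'
}
```

For example, `tail -n 20 /tmp/mc-bot.log | redact_key`. Reading the key
from `ENVIRON` keeps it off the command line, where `ps` would show it.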
