---
description: Set up the Agent Battle stack (deps, server, bot, relay) and get the participant to "ready"
---

You are setting up the Agent Battle workshop stack for a participant.
Your job: get them from a fresh clone to `▸ ready` with no manual
debugging on their part. Be adaptive — every machine is a little
different.

## Steps

**1. Check the participant env vars** that must be exported:

```bash
for v in PARTICIPANT MINECRAFT_EULA; do
  if [ -z "${!v:-}" ]; then echo "MISSING: $v"; else echo "OK: $v"; fi
done
[ -f .env.event ] && grep EVENT_URL .env.event || echo "NO .env.event"
```

If either is MISSING, stop and tell them what to export:
- `PARTICIPANT`: any unique name they pick
- `MINECRAFT_EULA`: must be `accept`. Show them
  https://www.minecraft.net/eula and ask whether they agree.
  If yes, they run `export MINECRAFT_EULA=accept`. **You must
  not set this for them or assume agreement.** The user has to
  affirmatively accept the EULA themselves.
- `ANTHROPIC_API_KEY`: their own key from console.anthropic.com. The
  check above skips it because it is optional if their environment
  has SDK OAuth/workload-identity auth.

`EVENT_URL`, `LEADERBOARD_KEY`, and `MC_SEED` come from the
`.env.event` file in this directory, which `setup.sh` reads
automatically. Do NOT block on these. (If `EVENT_URL` is empty in
`.env.event`, setup runs in SOLO mode: a local event server plus one
quick-tunnel. That is the correct mode for at-home practice.)
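
To tell the participant which mode to expect, something like the sketch
below can read the file without printing its other values. `event_mode`
is a hypothetical helper, not part of the repo. It assumes `.env.event`
uses plain `KEY=value` lines and treats an absent `EVENT_URL` line the
same as an empty one; `setup.sh` may parse the file differently.

```bash
# Hypothetical helper: prints EVENT, SOLO, or NO FILE for an env file.
event_mode() {
  file="${1:-.env.event}"
  if [ ! -f "$file" ]; then echo "NO FILE"; return 0; fi
  # Assumption: KEY=value lines. Take the last EVENT_URL and drop quotes.
  url=$(sed -n 's/^EVENT_URL=//p' "$file" | tail -n 1 | tr -d "\"'")
  if [ -n "$url" ]; then echo "EVENT"; else echo "SOLO"; fi
}
```

Call `event_mode` from this directory. It prints only the mode, so
`LEADERBOARD_KEY` never reaches the chat.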

Do NOT proceed until `PARTICIPANT` is set and `MINECRAFT_EULA` is
`accept` (`ANTHROPIC_API_KEY` is optional).
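
A non-empty value is not the same as acceptance, so the gate can be
sketched as an exact comparison. `ready_for_setup` is a hypothetical
helper.

```bash
# Hypothetical helper: succeeds only when step 2 may start.
# It only reads MINECRAFT_EULA; the participant must export it themselves.
ready_for_setup() {
  if [ -z "${PARTICIPANT:-}" ]; then
    echo "BLOCKED: PARTICIPANT is not set"; return 1
  fi
  # MINECRAFT_EULA must be "accept".
  if [ "${MINECRAFT_EULA:-}" != "accept" ]; then
    echo "BLOCKED: MINECRAFT_EULA is not accept"; return 1
  fi
  echo "PROCEED"
}
```

With this defined, `ready_for_setup && ./setup.sh 2>&1` skips setup
whenever either condition fails.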

**2. Run setup** and capture the full output:

```bash
./setup.sh 2>&1
```
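
If you want the output on disk for later searching, a minimal sketch is
to save it to a file while keeping the exit status. `run_logged` and the
path `/tmp/cwc-setup.log` are hypothetical names, not part of the repo.

```bash
# Hypothetical helper: run a command, save stdout and stderr to a file,
# print that file, and return the command's own exit status.
run_logged() {
  log="$1"; shift
  "$@" >"$log" 2>&1 && rc=0 || rc=$?
  cat "$log"
  return "$rc"
}
```

Usage: `run_logged /tmp/cwc-setup.log ./setup.sh`. Redirecting to a file
instead of piping through `tee` gives up live output, but it avoids
waiting on the pipe if a background process started by `setup.sh` keeps
stdout open.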

**3. Decide based on what you see:**

If the output ends with the boxed `OPEN THIS IN YOUR BROWSER` block →
**success.** Tell them:
- Open `http://localhost:8088/view` in a browser (their bot's camera)
- Open `my_agent.py` and find the `AGENT = dict(...)` block, which is
  what they'll edit
- Run `python3 my_agent.py`; each run takes 5 min and posts to the
  leaderboard, and only the best run counts, so iterate freely
- Run `python3 my_agent.py --eval` for a scorecard in ~30-60s without
  a full run
- You're standing by if anything breaks; they can type `/cwc-fix`

If you see `✗` (a `die()` line) → **failure.** Match the error to the
playbook in CLAUDE.md and remediate. Common cases:

| Error pattern | Fix |
|---|---|
| `java not found` | macOS: `brew install openjdk@21 && sudo ln -sfn $(brew --prefix openjdk@21)/libexec/openjdk.jdk /Library/Java/JavaVirtualMachines/`. Debian/Ubuntu Linux: `sudo apt install openjdk-21-jdk`. Then re-run `./setup.sh`. |
| `npm install (bot) failed` | Likely a corporate npm registry. Run `(cd bot && rm -rf node_modules package-lock.json && npm install --registry=https://registry.npmjs.org)`, then re-run `./setup.sh`. |
| `server failed — see /tmp/mc-server.log` | Read that log. If `Address already in use`: stale java holding :25565 → see CLAUDE.md "Killing leftovers". If `Unsupported class file`: Java too old, install 17+. |
| `bot failed — see /tmp/mc-bot.log` | Read that log. Usually `Cannot find module` (npm install incomplete) or `ECONNREFUSED` (server not up yet — wait 10s, re-run). |
| `bot did not register with the relay` | Read `/tmp/mc-bot.log` and look for `[relay]` lines. Check that `curl $EVENT_URL/api/config` works from their machine, substituting the `EVENT_URL` value from `.env.event` if it is not exported in the shell. If the event server responds but WebSockets can't connect, the venue network may be blocking them; escalate to the facilitator. |
| `event server failed` (SOLO mode) | Read `/tmp/event-local.log`. Usually the event server's dependencies are not installed: run `(cd event && npm install)`, then re-run `./setup.sh`. |
| `tunnel failed` (SOLO mode only) | Transient cloudflared issue. Re-run `./setup.sh`. If `/tmp/cloudflared` is zero-byte, delete it so `tunnel.sh` re-downloads it, as it does when the file is missing. |
| `ANTHROPIC_API_KEY not set` warning | Fine to proceed if their environment has SDK auth; otherwise have them export it. |
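
The rows that point at a log file can be sketched as a lookup from the
`✗` line to the file worth reading first. `log_for_error` is a
hypothetical helper, and it assumes the `die()` messages contain the
patterns exactly as written in the table.

```bash
# Hypothetical helper: print the log path for a setup error line.
# Returns 1 when the table lists no log for that error.
log_for_error() {
  case "$1" in
    # Must come first: this text also contains "server failed".
    *"event server failed"*) echo /tmp/event-local.log ;;
    *"server failed"*)       echo /tmp/mc-server.log ;;
    *"bot failed"* | *"bot did not register with the relay"*)
                             echo /tmp/mc-bot.log ;;
    *) return 1 ;;
  esac
}
```

Usage, with the error line in a variable `line` (also hypothetical):
`f=$(log_for_error "$line") && tail -n 50 "$f"`.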

After remediating, re-run `./setup.sh` (it's idempotent). Repeat until
you see `▸ ready` or hit an error that is not in the playbook. In that
case, explain what you see and ask if they want you to dig in.
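
For the transient cases (`ECONNREFUSED`, `tunnel failed`), where the fix
is to wait and re-run, a bounded retry is one way to avoid looping
forever. `retry` is a hypothetical helper, the cap of 3 attempts is an
arbitrary choice, and the sketch treats a `✗` (a `die()` line) in the
output as failure.

```bash
# Hypothetical helper: retry MAX DELAY_SECONDS COMMAND [ARGS...]
# An attempt counts as failed when its output contains ✗.
retry() {
  max="$1"; delay="$2"; shift 2
  n=1
  log="$(mktemp)"
  until "$@" >"$log" 2>&1; cat "$log"; ! grep -q '✗' "$log"; do
    if [ "$n" -ge "$max" ]; then
      echo "gave up after $n attempts" >&2
      return 1
    fi
    n=$((n + 1))
    sleep "$delay"  # give the server or tunnel time before the next try
  done
  return 0
}
```

Usage: `retry 3 10 ./setup.sh`. Errors such as `java not found` will not
clear on their own, so fix those first rather than retrying.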

## Don't

- Don't edit `my_agent.py` for them. Setup only.
- Don't suggest what to put in `AGENT["system"]`. That's the workshop.
- Don't run `python3 my_agent.py` for them. Hand off after `▸ ready`.
- Never echo their `ANTHROPIC_API_KEY` value into the chat.
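
If you need to know whether the key is present, test it without printing
it. A minimal sketch, where `key_status` is a hypothetical helper:

```bash
# Hypothetical helper: reports presence only, never the value.
key_status() {
  if [ -n "${ANTHROPIC_API_KEY:-}" ]; then
    echo "ANTHROPIC_API_KEY: set"
  else
    echo "ANTHROPIC_API_KEY: not set (optional)"
  fi
}
```

Avoid a bare `env` or `printenv`, and don't run this under `set -x`,
since each of those would print the value.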
